---
title: Include chat and session tags in a report
url: https://platform.claude.com/docs/en/manage-claude/usage-cost-analytics-api/projects-and-project-tags/chat-and-session-tags
description: Report Claude Enterprise usage and cost by tag, such as a cost code, across projects, chats, and sessions.
featureMetadata:
  status: beta
  betaHeader: analytics-usage-cost-2026-08-24
---

Chat and session tags label work done outside claude.ai projects: chats, Claude Code sessions, and Cowork sessions. A [Usage and Cost Analytics API](https://platform.claude.com/docs/en/manage-claude/usage-cost-analytics-api) report can count that work along with your projects. These reports are in beta for eligible Claude Enterprise organizations.

## When to use chat and session tags

Use chat and session tags when you:

* Charge costs back to departments or clients, and some of their work isn’t in a project
* Want to find out who has usage that isn’t assigned to a department

To count only project tags, use a [report by project tag](https://platform.claude.com/docs/en/manage-claude/usage-cost-analytics-api/projects-and-project-tags).

## How chat and session tags work

Suppose a project has the tag `cost_code` set to `CC-4410` and costs $200 USD. A chat outside the project has the same tag value and costs $50 USD. With chat and session tags, the total for `CC-4410` is $250 USD. A report by project tag shows $200 USD for `CC-4410` and lists the remaining $50 USD with no value.

Usage in a project counts toward the project’s tag value. Usage outside a project counts toward the tag value on its chat or session.
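
The following minimal sketch applies that rule to the `CC-4410` example. It models the rule locally and isn’t the API’s implementation. The record fields and function names are hypothetical.

```python
from collections import defaultdict

# Hypothetical records for illustration; these are not API response fields.
usage = [
    {"in_project": True, "project_value": "CC-4410", "own_value": None, "usd": 200},
    {"in_project": False, "project_value": None, "own_value": "CC-4410", "usd": 50},
]


def claude_apps_value(record):
    """Use the project's value inside a project, else the chat or session value."""
    return record["project_value"] if record["in_project"] else record["own_value"]


def project_tag_value(record):
    """Use only the project's value; usage outside a project has no value."""
    return record["project_value"] if record["in_project"] else None


def total_by(records, pick_value):
    """Add up cost for each value that pick_value returns (None means no value)."""
    totals = defaultdict(int)
    for record in records:
        totals[pick_value(record)] += record["usd"]
    return dict(totals)


print(total_by(usage, claude_apps_value))  # {'CC-4410': 250}
print(total_by(usage, project_tag_value))  # {'CC-4410': 200, None: 50}
```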

## Before you begin

You need the following:

* **Access, a tag key, and an Analytics API key:** Complete the [prerequisites for a report by project tag](https://platform.claude.com/docs/en/manage-claude/usage-cost-analytics-api/projects-and-project-tags#before-you-begin). Tagged projects are optional.
* **A tag that members can add to chats and sessions:** On the [tags page](https://claude.ai/admin-settings/tags) in claude.ai, an owner sets the tag’s **Chats and sessions** setting to **Optional** or **Required**.

Members can then [tag a chat or session](https://support.claude.com/en/articles/18251257-track-spend-by-cost-code-with-project-tags) that isn’t in a project.

## Get a month’s cost by tag

Group by `tags.claude_apps[cost_code]` to get the December 2026 cost for each `cost_code` value across projects, chats, and sessions. Replace `cost_code` with your own tag key wherever it appears, and keep `claude_apps` as written. Set `ANTHROPIC_API_KEY` to your Analytics API key.

<CodeGroup>
  ```bash cURL
  curl -g "https://api.anthropic.com/v1/organizations/analytics/cost?\
  starting_at=2026-12-01T00:00:00Z&\
  ending_at=2027-01-01T00:00:00Z&\
  group_by[]=tags.claude_apps[cost_code]&\
  limit=1000" \
    -H "anthropic-version: 2026-10-21" \
    -H "anthropic-beta: analytics-usage-cost-2026-08-24" \
    -H "x-api-key: $ANTHROPIC_API_KEY"
  ```

  ```bash CLI
  ant beta:organization:analytics:cost list \
    --starting-at 2026-12-01T00:00:00Z \
    --ending-at 2027-01-01T00:00:00Z \
    --group-by 'tags.claude_apps[cost_code]' \
    --limit 1000
  ```

  ```python Python
  import anthropic

  client = anthropic.Anthropic()

  rows = client.beta.organization.analytics.cost.list(
      starting_at="2026-12-01T00:00:00Z",
      ending_at="2027-01-01T00:00:00Z",
      group_by=["tags.claude_apps[cost_code]"],
      limit=1000,
  )

  for row in rows:
      tags = row.group.tags or {}
      cost_code = tags.get("claude_apps", {}).get("cost_code")
      print(f"{cost_code}: {row.cost.amount} cents")
  ```

  ```typescript TypeScript
  import Anthropic from "@anthropic-ai/sdk";

  const client = new Anthropic();

  const rows = await client.beta.organization.analytics.cost.list({
    starting_at: "2026-12-01T00:00:00Z",
    ending_at: "2027-01-01T00:00:00Z",
    group_by: ["tags.claude_apps[cost_code]"],
    limit: 1000
  });

  for await (const row of rows) {
    const costCode = row.group.tags?.claude_apps?.cost_code;
    console.log(`${costCode}: ${row.cost.amount} cents`);
  }
  ```

  ```csharp C#
  using System;
  using System.Collections.Generic;
  using Anthropic;

  AnthropicClient client = new();

  var page = await client.Beta.Organization.Analytics.Cost.List(
      new()
      {
          StartingAt = DateTimeOffset.Parse("2026-12-01T00:00:00Z"),
          EndingAt = DateTimeOffset.Parse("2027-01-01T00:00:00Z"),
          GroupBy = ["tags.claude_apps[cost_code]"],
          Limit = 1000,
      }
  );

  await foreach (var row in page.Paginate())
  {
      var costCode = row.Group.Tags?.GetValueOrDefault("claude_apps")?.GetValueOrDefault("cost_code");
      // The row with no tag value prints a blank cost code
      Console.WriteLine($"{costCode}: {row.Cost.Amount} cents");
  }
  ```

  ```go Go
  package main

  import (
  	"context"
  	"fmt"
  	"log"
  	"time"

  	"github.com/anthropics/anthropic-sdk-go/v2"
  )

  func main() {
  	client := anthropic.NewClient()

  	rows := client.Beta.Organization.Analytics.Cost.ListAutoPaging(
  		context.Background(),
  		anthropic.BetaOrganizationAnalyticsCostListParams{
  			StartingAt: time.Date(2026, time.December, 1, 0, 0, 0, 0, time.UTC),
  			EndingAt:   anthropic.Time(time.Date(2027, time.January, 1, 0, 0, 0, 0, time.UTC)),
  			GroupBy:    []anthropic.BetaAnalyticsCostGroupBy{"tags.claude_apps[cost_code]"},
  			Limit:      anthropic.Int(1000),
  		},
  	)

  	for rows.Next() {
  		row := rows.Current()
  		costCode := row.Group.Tags["claude_apps"]["cost_code"]
  		// The row with no tag value prints a blank cost code
  		fmt.Printf("%s: %s cents\n", costCode, row.Cost.Amount)
  	}
  	if err := rows.Err(); err != nil {
  		log.Fatal(err)
  	}
  }
  ```

  ```java Java
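  import com.anthropic.client.AnthropicClient;
  import com.anthropic.client.okhttp.AnthropicOkHttpClient;
  import com.anthropic.models.beta.organization.analytics.cost.CostListParams;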
  import java.time.OffsetDateTime;
  import java.util.Map;

  void main() {
      AnthropicClient client = AnthropicOkHttpClient.fromEnv();

      var params = CostListParams.builder()
          .startingAt(OffsetDateTime.parse("2026-12-01T00:00:00Z"))
          .endingAt(OffsetDateTime.parse("2027-01-01T00:00:00Z"))
          .addGroupBy("tags.claude_apps[cost_code]")
          .limit(1000)
          .build();
      var rows = client.beta().organization().analytics().cost().list(params);

      for (var row : rows.autoPager()) {
          var costCode = row.group().tags()
              .map(tags -> tags._additionalProperties().get("claude_apps"))
              .map(values -> values.convert(Map.class))
              .map(values -> values.get("cost_code"))
              .orElse(null);
          // The row with no tag value prints null
          IO.println(costCode + ": " + row.cost().amount() + " cents");
      }
  }
  ```

  ```php PHP
  <?php

  require __DIR__ . '/vendor/autoload.php';

  use Anthropic\Client;

  $client = new Client();

  $rows = $client->beta->organization->analytics->cost->list(
      startingAt: new \DateTimeImmutable('2026-12-01T00:00:00Z'),
      endingAt: new \DateTimeImmutable('2027-01-01T00:00:00Z'),
      groupBy: ['tags.claude_apps[cost_code]'],
      limit: 1000,
  );

  foreach ($rows->pagingEachItem() as $row) {
      $costCode = $row->group->tags['claude_apps']['cost_code'] ?? null;
      // The row with no tag value prints a blank cost code
      echo "{$costCode}: {$row->cost->amount} cents\n";
  }
  ```

  ```ruby Ruby
  require "anthropic"

  client = Anthropic::Client.new

  page = client.beta.organization.analytics.cost.list(
    starting_at: Time.utc(2026, 12, 1),
    ending_at: Time.utc(2027, 1, 1),
    group_by: ["tags.claude_apps[cost_code]"],
    limit: 1000
  )

  page.auto_paging_each do |row|
    cost_code = row.group.tags&.dig(:claude_apps, :cost_code)
    # The row with no tag value prints a blank cost code
    puts "#{cost_code}: #{row.cost.amount} cents"
  end
  ```

  ```rust Rust
  // cargo add anthropic --features admin
  let client = Client::from_env()?;

  let params = CostListParams::builder()
      .starting_at(Timestamp::try_from("2026-12-01T00:00:00Z")?)
      .ending_at(Timestamp::try_from("2027-01-01T00:00:00Z")?)
      .add_group_by("tags.claude_apps[cost_code]")
      .limit(1000)
      .build();
  let mut rows = client
      .beta()
      .organization()
      .analytics()
      .cost()
      .list(params)
      .auto_pager();

  while let Some(row) = rows.try_next().await? {
      let tags = row.group.tags.unwrap_or_default();
      let cost_code = tags
          .get("claude_apps")
          .and_then(|values| values.get("cost_code")?.as_deref())
          .unwrap_or("none");
      println!("{cost_code}: {} cents", row.cost.amount);
  }
  ```
</CodeGroup>
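
To reuse the request for another month or tag key, you might build its parameters in one place. This sketch assumes that a month runs from the first day of that month to the first day of the next, as in the December request. The helper name `month_report_params` is hypothetical.

```python
def month_report_params(tag_key, year, month):
    """Hypothetical helper: build the cost request parameters for one month."""
    # Assumption: the range ends at the start of the next month.
    # December rolls over to January of the following year.
    next_year, next_month = (year + 1, 1) if month == 12 else (year, month + 1)
    return {
        "starting_at": f"{year:04d}-{month:02d}-01T00:00:00Z",
        "ending_at": f"{next_year:04d}-{next_month:02d}-01T00:00:00Z",
        # Only the tag key changes; claude_apps stays as written.
        "group_by": [f"tags.claude_apps[{tag_key}]"],
        "limit": 1000,
    }


params = month_report_params("cost_code", 2026, 12)
print(params["ending_at"])  # 2027-01-01T00:00:00Z
print(params["group_by"])  # ['tags.claude_apps[cost_code]']
```

The keys match the keyword arguments in the Python request, so you can pass them as `client.beta.organization.analytics.cost.list(**params)`.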

The response has one row for each tag value that has usage or cost, plus one for usage with no value. A row’s `group` holds its value:

```json
{ "tags": { "claude_apps": { "cost_code": "CC-4410" } } }
```

Amounts are in cents. The guide to reports by project tag explains [what amounts include and how to get every page](https://platform.claude.com/docs/en/manage-claude/usage-cost-analytics-api/projects-and-project-tags#request-the-report).
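
As a minimal sketch, here’s one way to turn rows into dollar amounts. It assumes that you’ve parsed the rows as JSON, that each amount is a numeric string, and that the row with no value has a null or missing tag. The amounts and the name `dollars_by_value` are made up for illustration.

```python
from decimal import ROUND_HALF_UP, Decimal

# Made-up rows. Assumptions: amounts are numeric strings, and "no value" is null.
rows = [
    {"group": {"tags": {"claude_apps": {"cost_code": "CC-4410"}}}, "cost": {"amount": "25000"}},
    {"group": {"tags": {"claude_apps": {"cost_code": None}}}, "cost": {"amount": "1250"}},
]


def dollars_by_value(rows, tag_key):
    """Hypothetical helper: map each tag value (or None) to its cost in dollars."""
    report = {}
    for row in rows:
        tags = row["group"].get("tags") or {}
        value = (tags.get("claude_apps") or {}).get(tag_key)
        # Convert cents to dollars, then round to two decimal places.
        dollars = Decimal(str(row["cost"]["amount"])) / 100
        report[value] = dollars.quantize(Decimal("0.01"), rounding=ROUND_HALF_UP)
    return report


for value, dollars in dollars_by_value(rows, "cost_code").items():
    print(f"{value or 'no value'}: ${dollars}")
# CC-4410: $250.00
# no value: $12.50
```

`Decimal` avoids the rounding errors that binary floating-point numbers can introduce into currency amounts.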

## Change what the report covers

Start from the same request, and change it as follows:

| To get | Change |
| ----- | ----- |
| The part of each value’s cost that comes from projects | Also group by `claude_project_id`. For each value, add up the rows that have a project ID. |
| Who has usage with no tag value | Group by `actor` in place of the tag, and add a [`claude_apps` filter](https://platform.claude.com/docs/en/manage-claude/usage-cost-analytics-api/projects-and-project-tags/rules-and-limits#chat-and-session-tags) with an empty value. In a URL, that’s `tags[claude_apps][cost_code][]=`. |
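
The first change in the table can be sketched as follows. The sketch assumes that each row’s `group` holds `claude_project_id` next to `tags` and that the ID is null or missing for usage outside a project. The project IDs, amounts, and function name are hypothetical.

```python
from collections import defaultdict
from decimal import Decimal

TAGS = {"claude_apps": {"cost_code": "CC-4410"}}

# Made-up rows. Assumption: claude_project_id is None outside a project.
rows = [
    {"group": {"claude_project_id": "project-a", "tags": TAGS}, "cost": {"amount": "15000"}},
    {"group": {"claude_project_id": "project-b", "tags": TAGS}, "cost": {"amount": "5000"}},
    {"group": {"claude_project_id": None, "tags": TAGS}, "cost": {"amount": "5000"}},
]


def project_cents_by_value(rows, tag_key):
    """Hypothetical helper: add up only the rows that have a project ID."""
    totals = defaultdict(Decimal)
    for row in rows:
        group = row["group"]
        if group.get("claude_project_id") is None:
            continue  # Skip usage outside a project.
        tags = group.get("tags") or {}
        value = (tags.get("claude_apps") or {}).get(tag_key)
        totals[value] += Decimal(str(row["cost"]["amount"]))
    return dict(totals)


print(project_cents_by_value(rows, "cost_code"))  # {'CC-4410': Decimal('20000')}
```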

Before you change the range or add another dimension, check the [limits on grouping by `tags.claude_apps`](https://platform.claude.com/docs/en/manage-claude/usage-cost-analytics-api/projects-and-project-tags/rules-and-limits#limits-on-grouping-by-claude-apps).
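
For the report on who has usage with no tag value, a minimal sketch of the request URL might look like this. It combines the endpoint and parameters from the cURL request with the empty filter from the table. The function name `untagged_by_actor_url` is hypothetical.

```python
from urllib.parse import urlencode

BASE_URL = "https://api.anthropic.com/v1/organizations/analytics/cost"


def untagged_by_actor_url(tag_key, starting_at, ending_at):
    """Hypothetical helper: build the URL for untagged cost grouped by actor."""
    params = [
        ("starting_at", starting_at),
        ("ending_at", ending_at),
        ("group_by[]", "actor"),  # Replaces the tag grouping.
        (f"tags[claude_apps][{tag_key}][]", ""),  # The filter with an empty value.
        ("limit", 1000),
    ]
    # Leave brackets and colons unescaped to match the cURL request.
    return f"{BASE_URL}?{urlencode(params, safe='[]:')}"


url = untagged_by_actor_url("cost_code", "2026-12-01T00:00:00Z", "2027-01-01T00:00:00Z")
print(url)
```

If you pass this URL to curl, keep the `-g` flag. It turns off URL globbing, so curl sends the brackets literally.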

## Considerations

The [considerations for a report by project tag](https://platform.claude.com/docs/en/manage-claude/usage-cost-analytics-api/projects-and-project-tags#considerations) apply here too. Also plan for the following:

* **Earlier usage:** Usage keeps its tag value even if someone later changes the tag or moves the chat or session into or out of a project. After a move, [some older usage](https://platform.claude.com/docs/en/manage-claude/usage-cost-analytics-api/projects-and-project-tags/rules-and-limits#which-usage-can-change-projects) is an exception.
* **Cost with no value:** Some cost [has no tag value](https://platform.claude.com/docs/en/manage-claude/usage-cost-analytics-api/projects-and-project-tags/troubleshooting#claude-apps-value-is-null), even for a member who tags all their work.
* **Unknown values:** A value that [starts with `anthropic:unknown`](https://platform.claude.com/docs/en/manage-claude/usage-cost-analytics-api/projects-and-project-tags/troubleshooting#a-tag-value-starts-with-anthropic-unknown) isn’t one of the tag’s values.
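
To keep cost with no value and unknown values out of a chargeback, you could sort each row’s value first. This is a sketch that assumes a missing value arrives as null. The category names, function names, and amounts are hypothetical.

```python
from collections import defaultdict


def classify(value):
    """Hypothetical helper: sort a tag value into one of three categories."""
    if value is None:  # Assumption: a missing value arrives as null.
        return "no value"
    if value.startswith("anthropic:unknown"):
        return "unknown"  # Not one of the tag's values.
    return "chargeable"


def cents_by_category(pairs):
    """Add up cents for each category, given (tag value, cents) pairs."""
    totals = defaultdict(int)
    for value, cents in pairs:
        totals[classify(value)] += cents
    return dict(totals)


# Made-up pairs; the unknown value shows only the prefix.
pairs = [("CC-4410", 25000), (None, 1250), ("anthropic:unknown", 300)]
print(cents_by_category(pairs))
# {'chargeable': 25000, 'no value': 1250, 'unknown': 300}
```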