---
title: Report usage and cost by project and project tag
url: https://platform.claude.com/docs/en/manage-claude/usage-cost-analytics-api/projects-and-project-tags
description: Track spend by project or cost code. Break down Claude Enterprise usage and cost by claude.ai project or by project tag.
featureMetadata:
  status: beta
  betaHeader: analytics-usage-cost-2026-08-24
---

Suppose each department pays for the work in its own claude.ai projects, and you need last month’s spend for each project and its cost code. A [Usage and Cost Analytics API](https://platform.claude.com/docs/en/manage-claude/usage-cost-analytics-api) report that’s grouped by project and project tag gives you both. A project tag is a label that your organization puts on a claude.ai project. It has a tag key, such as `cost_code`, and a value, such as `CC-4410`.

## When to use reports by project and project tag

Use reports by project and project tag when you:

* Charge the work in your projects back to a cost center, a client-matter number, or another code
* Want to know which projects cost the most
* Need the numbers for only one project or one code
* Load usage and cost for each project into your own systems

Use something else when you:

* Want totals or a CSV file without writing code: the [spend by project or tag](https://claude.ai/admin-settings/usage/projects) page in claude.ai, for the periods that it offers
* Want totals that include tags on chats and sessions, as the spend page’s totals do: [Include chat and session tags in a report](https://platform.claude.com/docs/en/manage-claude/usage-cost-analytics-api/projects-and-project-tags/chat-and-session-tags)
* Want to set a spend limit on each member: [Spend Limits API](https://platform.claude.com/docs/en/manage-claude/spend-limits-api)

These reports are only for Claude Enterprise organizations. In a Claude Console organization, break down cost by workspace with the [Usage and Cost Analytics API](https://platform.claude.com/docs/en/manage-claude/usage-cost-analytics-api).

## How reports by project and project tag work

You can group a report by project, by project tag, or by both. Grouped by both, the report has one row for each combination of project and tag value that has usage or cost. For example, a month’s report can have these rows, shown with names in place of project IDs:

| Project | `cost_code` | Cost (USD) |
| ----- | ----- | ----- |
| Market analysis | `CC-4410` | $864 |
| `null` | `null` | $500 |
| Contract review | `CC-4410` | $300 |
| Office move | `null` | $150 |

A `null` marks usage that has no project or no tag value. Grouped by `cost_code` only, the same month has two rows: $1,164 USD for `CC-4410` and $650 USD for `null`.
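
The following minimal sketch shows how the four example rows collapse into those two totals. It works on the table’s values directly. The tuple layout and the `total_by_cost_code` helper are assumptions for illustration, not part of the API.

```python
from collections import defaultdict

# Rows from the example table: (project name, cost_code value, cost in USD).
# None stands in for `null`. This tuple layout is an assumption for the sketch.
rows = [
    ("Market analysis", "CC-4410", 864),
    (None, None, 500),
    ("Contract review", "CC-4410", 300),
    ("Office move", None, 150),
]


def total_by_cost_code(rows):
    """Hypothetical helper: ignore the project and sum the cost for each tag value."""
    totals = defaultdict(int)
    for _project, cost_code, cost_usd in rows:
        totals[cost_code] += cost_usd
    return dict(totals)


print(total_by_cost_code(rows))  # {'CC-4410': 1164, None: 650}
```

The `null` total combines two different cases: usage with no project, and usage in a project that has no tag value.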

Usage counts toward the value that its project had when the usage occurred, so setting, changing, or removing a project tag doesn’t move earlier usage. Only a project’s own tags count: usage outside a project has no tag value in these reports, even if its chat or session has a tag.
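
One way to picture this rule is as a point-in-time lookup. The following sketch models the rule and isn’t how the service is implemented. The `tag_history` data, the `project_a` ID, the `CC-7002` value, and the `tag_value_at` helper are all hypothetical, and the sketch assumes that a tag change takes effect at the exact time it’s recorded.

```python
from bisect import bisect_right
from datetime import datetime, timezone


def november(day):
    """Return midnight UTC on the given day of November 2026."""
    return datetime(2026, 11, day, tzinfo=timezone.utc)


# Hypothetical history: (time the change took effect, new value), sorted by time.
# A value of None would mean that the tag was removed.
tag_history = {
    "project_a": [(november(5), "CC-4410"), (november(20), "CC-7002")],
}


def tag_value_at(project_id, occurred_at):
    """Hypothetical helper: the value that usage at `occurred_at` counts toward."""
    if project_id is None:
        return None  # Usage outside a project has no tag value.
    changes = tag_history.get(project_id, [])
    times = [changed_at for changed_at, _value in changes]
    # Count the changes made at or before the usage, then take the latest one.
    index = bisect_right(times, occurred_at)
    return changes[index - 1][1] if index else None


print(tag_value_at("project_a", november(3)))   # None
print(tag_value_at("project_a", november(10)))  # CC-4410
print(tag_value_at("project_a", november(25)))  # CC-7002
```

In this model, the change on November 20 leaves the usage from November 10 under `CC-4410`.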

## Before you begin

You need the following:

* **Access to project tags:** [Track spend by cost code with project tags](https://support.claude.com/en/articles/18251257-track-spend-by-cost-code-with-project-tags) says who has access, how to set up tags, and which products record a project.
* **A tag key:** This is the tag’s name on the [tags page](https://claude.ai/admin-settings/tags) under **Organization settings** in claude.ai, in lowercase and with an underscore for each space. For example, for **Cost code**, use `cost_code`.
* **Tagged projects:** Set the tag on your projects in claude.ai or [through the Admin API](https://platform.claude.com/docs/en/manage-claude/project-tags#tag-a-project).
* **An Analytics API key with the `read:analytics` scope:** Your primary owner [turns on the Analytics API and creates the key](https://platform.claude.com/docs/en/manage-claude/analytics-api#get-access-to-the-claude-enterprise-analytics-api). A [parent organization’s key](https://platform.claude.com/docs/en/manage-claude/usage-cost-analytics-api/projects-and-project-tags/rules-and-limits#if-you-use-a-parent-organizations-key) can’t report by project tag.
* **The latest SDK or `ant` CLI, if you use one:** See [Client SDKs](https://platform.claude.com/docs/en/cli-sdks-libraries/overview#client-sdks) or [CLI installation](https://platform.claude.com/docs/en/cli-sdks-libraries/cli/quickstart#installation).

The request samples on this page read the Analytics API key from the `ANTHROPIC_API_KEY` environment variable.
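
If you start from a tag’s name on the tags page, the tag key rule can be sketched as follows. The `tag_key` and `tag_group_by` helpers are hypothetical. The sketch applies only the two stated steps (lowercase, and an underscore for each space) and assumes that the name needs no other changes.

```python
def tag_key(display_name):
    """Hypothetical helper: lowercase the name and replace each space with "_"."""
    # Assumption: no characters other than spaces need to change.
    return display_name.lower().replace(" ", "_")


def tag_group_by(display_name):
    """Hypothetical helper: build the group-by value for a project tag."""
    return f"tags.claude_project[{tag_key(display_name)}]"


print(tag_key("Cost code"))       # cost_code
print(tag_group_by("Cost code"))  # tags.claude_project[cost_code]
```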

## Get a month’s cost by project and project tag

Get the cost for November 2026 by project and `cost_code` value, and then match the project IDs to names.

### Request the report

Before you send the request, replace `cost_code` with your own tag key wherever it appears, and keep `claude_project` as written. For another month, change both dates.

<CodeGroup>
  ```bash cURL
  curl -g "https://api.anthropic.com/v1/organizations/analytics/cost?\
  starting_at=2026-11-01T00:00:00Z&\
  ending_at=2026-12-01T00:00:00Z&\
  group_by[]=claude_project_id&\
  group_by[]=tags.claude_project[cost_code]&\
  limit=1000" \
    -H "anthropic-version: 2026-10-21" \
    -H "anthropic-beta: analytics-usage-cost-2026-08-24" \
    -H "x-api-key: $ANTHROPIC_API_KEY"
  ```

  ```bash CLI
  ant beta:organization:analytics:cost list \
    --starting-at 2026-11-01T00:00:00Z \
    --ending-at 2026-12-01T00:00:00Z \
    --group-by claude_project_id \
    --group-by 'tags.claude_project[cost_code]' \
    --limit 1000
  ```

  ```python Python
  client = anthropic.Anthropic()

  rows = client.beta.organization.analytics.cost.list(
      starting_at="2026-11-01T00:00:00Z",
      ending_at="2026-12-01T00:00:00Z",
      group_by=["claude_project_id", "tags.claude_project[cost_code]"],
      limit=1000,
  )

  for row in rows:
      tags = row.group.tags or {}
      cost_code = tags.get("claude_project", {}).get("cost_code")
      print(f"{row.group.claude_project_id}, {cost_code}: {row.cost.amount}")
  ```

  ```typescript TypeScript
  import Anthropic from "@anthropic-ai/sdk";

  const client = new Anthropic();

  const rows = await client.beta.organization.analytics.cost.list({
    starting_at: "2026-11-01T00:00:00Z",
    ending_at: "2026-12-01T00:00:00Z",
    group_by: ["claude_project_id", "tags.claude_project[cost_code]"],
    limit: 1000
  });

  for await (const row of rows) {
    const costCode = row.group.tags?.claude_project?.cost_code;
    console.log(`${row.group.claude_project_id}, ${costCode}: ${row.cost.amount}`);
  }
  ```

  ```csharp C#
  using System;
  using System.Collections.Generic;
  using Anthropic;
  using Anthropic.Models.Beta.Organization.Analytics.Cost;

  AnthropicClient client = new();

  var page = await client.Beta.Organization.Analytics.Cost.List(
      new()
      {
          StartingAt = DateTimeOffset.Parse("2026-11-01T00:00:00Z"),
          EndingAt = DateTimeOffset.Parse("2026-12-01T00:00:00Z"),
          GroupBy = [BetaAnalyticsCostGroupBy.ClaudeProjectID, "tags.claude_project[cost_code]"],
          Limit = 1000,
      }
  );

  await foreach (var row in page.Paginate())
  {
      var costCode = row.Group.Tags
          ?.GetValueOrDefault("claude_project")
          ?.GetValueOrDefault("cost_code");
      Console.WriteLine($"{row.Group.ClaudeProjectID}, {costCode}: {row.Cost.Amount}");
  }
  ```

  ```go Go
  package main

  import (
  	"context"
  	"fmt"
  	"log"
  	"time"

  	"github.com/anthropics/anthropic-sdk-go/v2"
  )

  func main() {
  	client := anthropic.NewClient()

  	rows := client.Beta.Organization.Analytics.Cost.ListAutoPaging(
  		context.Background(),
  		anthropic.BetaOrganizationAnalyticsCostListParams{
  			StartingAt: time.Date(2026, time.November, 1, 0, 0, 0, 0, time.UTC),
  			EndingAt:   anthropic.Time(time.Date(2026, time.December, 1, 0, 0, 0, 0, time.UTC)),
  			GroupBy: []anthropic.BetaAnalyticsCostGroupBy{
  				anthropic.BetaAnalyticsCostGroupByClaudeProjectID,
  				"tags.claude_project[cost_code]",
  			},
  			Limit: anthropic.Int(1000),
  		},
  	)

  	// The auto-pager requests every page. A missing tag value reads as "".
  	for rows.Next() {
  		row := rows.Current()
  		costCode := row.Group.Tags["claude_project"]["cost_code"]
  		fmt.Printf("%s, %s: %s\n", row.Group.ClaudeProjectID, costCode, row.Cost.Amount)
  	}
  	if err := rows.Err(); err != nil {
  		log.Fatal(err)
  	}
  }
  ```

  ```java Java
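  import com.anthropic.client.AnthropicClient;
  import com.anthropic.client.okhttp.AnthropicOkHttpClient;
  import com.anthropic.models.beta.organization.analytics.cost.BetaAnalyticsCostGroupBy;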
  import com.anthropic.models.beta.organization.analytics.cost.CostListParams;
  import java.time.OffsetDateTime;
  import java.util.Map;

  void main() {
      AnthropicClient client = AnthropicOkHttpClient.fromEnv();

      var params = CostListParams.builder()
          .startingAt(OffsetDateTime.parse("2026-11-01T00:00:00Z"))
          .endingAt(OffsetDateTime.parse("2026-12-01T00:00:00Z"))
          .addGroupBy(BetaAnalyticsCostGroupBy.CLAUDE_PROJECT_ID)
          .addGroupBy("tags.claude_project[cost_code]")
          .limit(1000)
          .build();
      var rows = client.beta().organization().analytics().cost().list(params);

      for (var row : rows.autoPager()) {
          var costCode = row.group().tags()
              .map(tags -> tags._additionalProperties().get("claude_project"))
              .map(project -> project.convert(Map.class))
              .map(project -> project.get("cost_code"))
              .orElse(null);
          var projectId = row.group().claudeProjectId().orElse(null);
          IO.println(projectId + ", " + costCode + ": " + row.cost().amount());
      }
  }
  ```

  ```php PHP
  <?php

  require_once __DIR__ . '/vendor/autoload.php';

  use Anthropic\Client;

  $client = new Client();

  $rows = $client->beta->organization->analytics->cost->list(
      startingAt: new \DateTimeImmutable('2026-11-01T00:00:00Z'),
      endingAt: new \DateTimeImmutable('2026-12-01T00:00:00Z'),
      groupBy: ['claude_project_id', 'tags.claude_project[cost_code]'],
      limit: 1000,
  );

  foreach ($rows->pagingEachItem() as $row) {
      $costCode = $row->group->tags['claude_project']['cost_code'] ?? null;
      echo "{$row->group->claudeProjectID}, {$costCode}: {$row->cost->amount}\n";
  }
  ```

  ```ruby Ruby
  require "anthropic"

  client = Anthropic::Client.new

  page = client.beta.organization.analytics.cost.list(
    starting_at: Time.utc(2026, 11, 1),
    ending_at: Time.utc(2026, 12, 1),
    group_by: [:claude_project_id, "tags.claude_project[cost_code]"],
    limit: 1000
  )

  page.auto_paging_each do |row|
    cost_code = row.group.tags&.dig(:claude_project, :cost_code)
    puts "#{row.group.claude_project_id}, #{cost_code}: #{row.cost.amount}"
  end
  ```
</CodeGroup>
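
If you run this report every month, you can compute the dates and the group-by values instead of editing them by hand. The following is a minimal sketch that copies the sample’s pattern: midnight UTC on the first day of the month through midnight UTC on the first day of the next month. The `monthly_cost_params` helper is hypothetical.

```python
def monthly_cost_params(year, month, tag_key):
    """Hypothetical helper: build the sample request's parameters for any month."""
    # December rolls over to January of the next year.
    next_year, next_month = (year + 1, 1) if month == 12 else (year, month + 1)
    return {
        "starting_at": f"{year:04d}-{month:02d}-01T00:00:00Z",
        "ending_at": f"{next_year:04d}-{next_month:02d}-01T00:00:00Z",
        "group_by": ["claude_project_id", f"tags.claude_project[{tag_key}]"],
        "limit": 1000,
    }


params = monthly_cost_params(2026, 12, "cost_code")
print(params["starting_at"])  # 2026-12-01T00:00:00Z
print(params["ending_at"])    # 2027-01-01T00:00:00Z
```

The keys match the keyword arguments in the Python sample, so you can pass the result to the same call with `**params`.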

The response’s `data` list holds the rows. The following is one row, with `group` abbreviated:

```json
{
  "starting_at": "2026-11-01T00:00:00Z",
  "ending_at": "2026-12-01T00:00:00Z",
  "group": {
    ...,
    "claude_project_id": "claude_proj_01KGp4eZNug9ri4kE35RSppq",
    ...,
    "tags": {
      "claude_project": {
        "cost_code": "CC-4410"
      }
    },
    ...
  },
  "cost": {
    "currency": "USD",
    "amount": "86400.000000",
    "list_amount": "96000.000000",
    "requests": 3120
  }
}
```

Amounts are decimal strings in cents, so `"86400.000000"` is $864.00 USD. Each row has two amounts:

* `amount` is the cost after discounts and before any credits. Use it to charge departments. It might not match your invoice.
* `list_amount` is the cost at list prices.

On a seat-based Enterprise plan, neither amount includes usage that seats cover.
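
The following minimal sketch converts both amounts from the example row to dollars. It uses `Decimal` so that the conversion avoids binary floating-point error. The `cents_to_dollars` and `format_usd` helpers are hypothetical, and rounding half up is an assumption, so use the rounding rule that your finance team follows.

```python
from decimal import ROUND_HALF_UP, Decimal

# The amounts from the example row, as decimal strings in cents.
cost = {"amount": "86400.000000", "list_amount": "96000.000000"}


def cents_to_dollars(amount):
    """Hypothetical helper: convert a decimal string in cents to dollars, unrounded."""
    return Decimal(amount) / 100


def format_usd(dollars):
    """Hypothetical helper: round to whole cents for display."""
    # Assumption: round half up.
    rounded = dollars.quantize(Decimal("0.01"), rounding=ROUND_HALF_UP)
    return f"${rounded:,}"


net = cents_to_dollars(cost["amount"])
list_price = cents_to_dollars(cost["list_amount"])
print(format_usd(net))               # $864.00
print(format_usd(list_price))        # $960.00
print(format_usd(list_price - net))  # $96.00
```

Add up the unrounded values first and round only the final total, so that rounding on each row doesn’t accumulate.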

The SDK and the `ant` CLI request every page for you. With cURL, request each page yourself: send the same request again with `page` set to the previous response’s `next_page` value, and stop when a response’s `has_more` is `false`.
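
If you call the endpoint over plain HTTP, the paging loop can be sketched as follows. The URL, headers, and field names come from this page. The `fetch_page` and `list_rows` helpers and the stub pages are hypothetical, and the sketch leaves the brackets in the query string unencoded, as the cURL sample does. It has no retry or error handling.

```python
import json
import os
from urllib.parse import urlencode
from urllib.request import Request, urlopen

URL = "https://api.anthropic.com/v1/organizations/analytics/cost"


def fetch_page(params):
    """Hypothetical helper: send one request and return the parsed JSON body."""
    # Leave brackets and colons unencoded, as in the cURL sample.
    query = urlencode(params, safe="[]:")
    request = Request(
        f"{URL}?{query}",
        headers={
            "anthropic-version": "2026-10-21",
            "anthropic-beta": "analytics-usage-cost-2026-08-24",
            "x-api-key": os.environ["ANTHROPIC_API_KEY"],
        },
    )
    with urlopen(request) as response:
        return json.load(response)


def list_rows(params, fetch=fetch_page):
    """Hypothetical helper: yield the rows from every page of the report."""
    page_params = list(params)
    while True:
        body = fetch(page_params)
        yield from body["data"]
        if not body["has_more"]:
            return
        # Repeat the same request, adding only the `page` parameter.
        page_params = list(params) + [("page", body["next_page"])]


# A list of pairs, because group_by[] appears twice.
params = [
    ("starting_at", "2026-11-01T00:00:00Z"),
    ("ending_at", "2026-12-01T00:00:00Z"),
    ("group_by[]", "claude_project_id"),
    ("group_by[]", "tags.claude_project[cost_code]"),
    ("limit", 1000),
]

# Hypothetical stub pages, so that the loop runs without a network call.
stub_pages = {
    None: {"data": ["row 1", "row 2"], "has_more": True, "next_page": "p2"},
    "p2": {"data": ["row 3"], "has_more": False, "next_page": None},
}
rows = list(list_rows(params, fetch=lambda p: stub_pages[dict(p).get("page")]))
print(rows)  # ['row 1', 'row 2', 'row 3']
```

To send real requests, call `list_rows(params)` without the `fetch` argument.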

### Match project IDs to names

Reports show projects as IDs, not names. To get the names of November’s projects, use the same Analytics API key to call the Claude Enterprise Analytics API endpoint that matches the ID’s prefix. Send `starting_date=2026-11-01` and `ending_date=2026-12-01`. The ending date is exclusive.

| ID starts with | Endpoint |
| ----- | ----- |
| `claude_proj_` | [Get Chat Project Usage](https://platform.claude.com/docs/en/api/beta/organization/analytics/apps/chat/projects/list) |
| `chan_`, for the [new projects experience](https://code.claude.com/docs/en/claude-projects) | [Get Project Usage](https://platform.claude.com/docs/en/api/beta/organization/analytics/projects/list) |

Both endpoints are paged, so send each request again with `page` set to `next_page` until `next_page` is `null`. The SDK and the `ant` CLI can do this for you.

Match each report row’s `claude_project_id` (Java: `claudeProjectId`; PHP: `claudeProjectID`; C#, Go: `ClaudeProjectID`) to a `project_id` (Java: `projectId`; PHP: `projectID`; C#, Go: `ProjectID`) in the response, and read its `project_name` (Java, PHP: `projectName`; C#, Go: `ProjectName`). Either endpoint can leave [a project without a name](https://platform.claude.com/docs/en/manage-claude/usage-cost-analytics-api/projects-and-project-tags/troubleshooting#a-project-has-no-name).
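
The matching step can be sketched as a dictionary lookup. The sketch assumes that you already collected every page from both endpoints into one list of records with `project_id` and `project_name` fields. The helpers, the `chan_example` ID, the pairing of the first ID with a name, and the fallback labels are hypothetical.

```python
# Assumed input: records from both project usage endpoints, all pages combined.
# The values are hypothetical.
project_records = [
    {
        "project_id": "claude_proj_01KGp4eZNug9ri4kE35RSppq",
        "project_name": "Market analysis",
    },
    {"project_id": "chan_example", "project_name": None},
]


def index_names(records):
    """Hypothetical helper: map each project ID to its name, which can be None."""
    return {record["project_id"]: record.get("project_name") for record in records}


def project_label(row, names):
    """Hypothetical helper: choose a display label for one report row."""
    project_id = row["group"].get("claude_project_id")
    if project_id is None:
        return "(no project)"
    # Fall back to the ID when the project is missing or has no name.
    return names.get(project_id) or project_id


names = index_names(project_records)
for project_id in ["claude_proj_01KGp4eZNug9ri4kE35RSppq", "chan_example", None]:
    row = {"group": {"claude_project_id": project_id}}
    print(project_label(row, names))
# Market analysis
# chan_example
# (no project)
```

Falling back to the ID keeps every row in the output, so a missing name doesn’t drop cost from your totals.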

## Check the result

Send the sample request again without either group-by value. It returns a single row that totals the whole range. Apart from rounding in the last few decimal places, the `amount` (C#, Go: `Amount`) values in the grouped report’s rows, from every page, add up to that total. If they don’t, find out why [the rows don’t add up](https://platform.claude.com/docs/en/manage-claude/usage-cost-analytics-api/projects-and-project-tags/troubleshooting#if-the-rows-dont-add-up).
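
A minimal sketch of this check follows, using the costs from the example table expressed in cents. The `rows_add_up` helper is hypothetical, and the tolerance of 0.01 cents is an assumption, not a documented bound.

```python
from decimal import Decimal

# Assumption: differences up to 0.01 cents count as rounding.
TOLERANCE_CENTS = Decimal("0.01")


def rows_add_up(grouped_rows, total_row):
    """Hypothetical helper: compare the grouped rows' sum with the ungrouped total."""
    grouped_sum = sum(
        (Decimal(row["cost"]["amount"]) for row in grouped_rows), Decimal(0)
    )
    total = Decimal(total_row["cost"]["amount"])
    return abs(grouped_sum - total) <= TOLERANCE_CENTS


# The example table's costs in cents: $864, $500, $300, and $150.
amounts = ["86400.000000", "50000.000000", "30000.000000", "15000.000000"]
grouped_rows = [{"cost": {"amount": amount}} for amount in amounts]
total_row = {"cost": {"amount": "181400.000000"}}

print(rows_add_up(grouped_rows, total_row))       # True
print(rows_add_up(grouped_rows[:-1], total_row))  # False, because a row is missing
```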

## Change what the report covers

Start from the same request, and change one part of it:

| To get | Change |
| ----- | ----- |
| One total for each value of the project tag | Leave out the `claude_project_id` group-by value. |
| One total for each project | Leave out the `tags.claude_project[cost_code]` group-by value. |
| Only the rows for one project or one code | Add a [project or project tag filter](https://platform.claude.com/docs/en/manage-claude/usage-cost-analytics-api/projects-and-project-tags/rules-and-limits#group-and-filter-parameters). |
| Separate rows for each day | Set `time_bucket_width` (Java, PHP: `timeBucketWidth`; C#, Go: `TimeBucketWidth`) to `1d`. |
| Token usage | Send the same parameters to the [usage endpoint](https://platform.claude.com/docs/en/manage-claude/usage-cost-analytics-api#usage-endpoint). Its rows have `usage` (C#, Go: `Usage`) in place of `cost` (C#, Go: `Cost`). |

Like the sample request, each of these can cover up to 31 days. The [limits on grouping by project or project tag](https://platform.claude.com/docs/en/manage-claude/usage-cost-analytics-api/projects-and-project-tags/rules-and-limits#limits-on-grouping) cover shorter time buckets and other dimensions.
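
To cover a longer period, one option is to split it into ranges of up to 31 days and send one request for each. The `split_range` helper in this sketch is hypothetical. It assumes that `ending_at` is exclusive, as the sample’s month boundaries suggest, so that adjacent ranges don’t overlap.

```python
from datetime import datetime, timedelta, timezone

MAX_SPAN = timedelta(days=31)


def split_range(start, end):
    """Hypothetical helper: yield back-to-back ranges of at most 31 days."""
    # Assumption: each range's end is exclusive, so it can start the next range.
    while start < end:
        stop = min(start + MAX_SPAN, end)
        yield start, stop
        start = stop


quarter = list(
    split_range(
        datetime(2026, 10, 1, tzinfo=timezone.utc),
        datetime(2027, 1, 1, tzinfo=timezone.utc),
    )
)
for start, stop in quarter:
    print(start.date(), stop.date())
# 2026-10-01 2026-11-01
# 2026-11-01 2026-12-02
# 2026-12-02 2027-01-01
```

These ranges don’t follow calendar months. If you charge costs back monthly, send one request for each calendar month instead.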

## Considerations

Before you charge costs back from these reports, plan for the following:

* **Cost with no project:** Reports list some cost under no project, such as part of each claude.ai Research run’s cost and most usage from before reporting by project was available to your organization. See [what rows with no project hold](https://platform.claude.com/docs/en/manage-claude/usage-cost-analytics-api/projects-and-project-tags/troubleshooting#rows-with-no-project-or-tag-value).
* **Project tag timing:** Tag a project before work starts in it. The project tags guide says [when reports show a project tag](https://platform.claude.com/docs/en/manage-claude/project-tags/rules-and-limits#when-reports-show-a-tag).
* **Past months:** A past month’s total for a project or tag value can change, even if its rows add up, and no fixed date marks it as final. Save each month’s report, and request the month again later to see whether [its rows changed](https://platform.claude.com/docs/en/manage-claude/usage-cost-analytics-api/projects-and-project-tags/troubleshooting#a-past-months-rows-changed).
* **Self-reported projects and tags:** People choose the project for their work and the tags on that project. Claude doesn’t check that the work belongs to the project or tag.
* **Upgraded projects:** Reports can list a project that was [upgraded to the new projects experience](https://platform.claude.com/docs/en/manage-claude/usage-cost-analytics-api/projects-and-project-tags/rules-and-limits#if-a-project-was-upgraded) under two IDs, so it can have two rows.
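
To see whether a past month changed, you can compare the saved report with a new one, keyed on project ID and tag value. The following is a minimal sketch that assumes both reports are lists of rows shaped like the example JSON row. The helpers, the project IDs, and the changed amounts are hypothetical.

```python
from collections import defaultdict
from decimal import Decimal


def totals_by_key(rows, tag_key="cost_code"):
    """Hypothetical helper: sum `amount` for each (project ID, tag value) pair."""
    totals = defaultdict(Decimal)
    for row in rows:
        group = row["group"]
        tags = (group.get("tags") or {}).get("claude_project") or {}
        key = (group.get("claude_project_id"), tags.get(tag_key))
        totals[key] += Decimal(row["cost"]["amount"])
    return totals


def changed_rows(saved_rows, latest_rows):
    """Hypothetical helper: map each changed pair to its difference in cents."""
    saved, latest = totals_by_key(saved_rows), totals_by_key(latest_rows)
    changes = {}
    # The union also catches rows that appear in only one of the reports.
    for key in saved.keys() | latest.keys():
        difference = latest.get(key, Decimal(0)) - saved.get(key, Decimal(0))
        if difference:
            changes[key] = difference
    return changes


def make_row(project_id, cost_code, amount):
    """Build a hypothetical row with only the fields that this sketch reads."""
    return {
        "group": {
            "claude_project_id": project_id,
            "tags": {"claude_project": {"cost_code": cost_code}},
        },
        "cost": {"amount": amount},
    }


saved = [make_row("project_a", "CC-4410", "86400"), make_row(None, None, "50000")]
latest = [make_row("project_a", "CC-4410", "86900"), make_row(None, None, "50000")]
print(changed_rows(saved, latest))  # {('project_a', 'CC-4410'): Decimal('500')}
```

An empty result means only that the two reports match, not that the month is final.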

## Availability

Grouping by project and grouping by project tag are in beta and available only to Claude Enterprise organizations with access to project tags.

## More on reports by project and project tag

<CardGroup cols={2}>
  <Card title="Troubleshoot reports by project and project tag" icon="wrench" href="https://platform.claude.com/docs/en/manage-claude/usage-cost-analytics-api/projects-and-project-tags/troubleshooting">
    Match an error or an unexpected row to its cause
  </Card>
</CardGroup>

## Reference

<CardGroup cols={2}>
  <Card title="Rules and limits for reports by project and project tag" icon="list" href="https://platform.claude.com/docs/en/manage-claude/usage-cost-analytics-api/projects-and-project-tags/rules-and-limits">
    Look up group and filter parameters, limits, and special cases
  </Card>
</CardGroup>

## Related topics

<CardGroup cols={2}>
  <Card title="Classify Claude Enterprise usage and cost with project tags" icon="key" href="https://platform.claude.com/docs/en/manage-claude/project-tags">
    Set project tags from your own systems through the Admin API
  </Card>
</CardGroup>