---
title: Rules and limits for reports by project and project tag
url: https://platform.claude.com/docs/en/manage-claude/usage-cost-analytics-api/projects-and-project-tags/rules-and-limits
description: The parameters, limits, and rules for grouping and filtering usage and cost by project and project tag, including parent organizations and upgraded projects.
featureMetadata:
  status: beta
  betaHeader: analytics-usage-cost-2026-08-24
---

These rules and limits apply when you [report usage and cost by project and project tag](https://platform.claude.com/docs/en/manage-claude/usage-cost-analytics-api/projects-and-project-tags).

## Group and filter parameters

The [usage endpoint](https://platform.claude.com/docs/en/api/beta/organization/analytics/usage/list) and the [cost endpoint](https://platform.claude.com/docs/en/api/beta/organization/analytics/cost/list) both take the parameters in this section.

<Warning>
  A project tag filter’s keys and values are part of the URL, so they can appear in request logs. See [how to keep a value out of the URL](https://platform.claude.com/docs/en/manage-claude/usage-cost-analytics-api/projects-and-project-tags/rules-and-limits#project-tag-filters-in-request-logs).
</Warning>

Put your own tag key and value in place of `cost_code` and `CC-4410`, and keep `claude_project` as written:

| To get | Send |
| ----- | ----- |
| One row for each project | `group_by[]=claude_project_id` |
| One row for each value of the tag | `group_by[]=tags.claude_project[cost_code]` |
| Only the projects that you name | `claude_project_ids[]=claude_proj_...` |
| Only usage that has that value for the tag | `tags[claude_project][cost_code][]=CC-4410` |

These rules apply to the forms in the table:

* **Tag forms:** Grouping and filtering use different forms. A group-by value starts with `tags.`, and a filter starts with `tags[`.
* **Project IDs:** Use a report row’s `claude_project_id` (java: `claudeProjectId`; php: `claudeProjectID`; csharp, go: `ClaudeProjectID`), or [find a project’s ID](https://platform.claude.com/docs/en/manage-claude/project-tags#find-a-projects-id) in the project tags guide. For an [upgraded project](https://platform.claude.com/docs/en/manage-claude/usage-cost-analytics-api/projects-and-project-tags/rules-and-limits#if-a-project-was-upgraded), add an entry for each of its IDs.
* **Special characters:** If a key or value contains special characters, follow the [rules for keys and values](https://platform.claude.com/docs/en/manage-claude/usage-cost-analytics-api/projects-and-project-tags/rules-and-limits#project-tag-keys-and-values).
* **Brackets in cURL:** Use the `-g` option so that cURL sends the brackets as written instead of reading them as a URL globbing pattern.

The table shows the forms for a URL that you write yourself. The SDK and the `ant` CLI build the same forms from these parameters:

* **Group by project or project tag:** `group_by` (cli: `--group-by`; java, php: `groupBy`; csharp, go: `GroupBy`) takes the text after `group_by[]=`.
* **Filter by project:** `claude_project_ids` (cli: `--claude-project-id`; java: `claudeProjectIds`; php: `claudeProjectIDs`; csharp: `ClaudeProjectIds`; go: `ClaudeProjectIDs`) takes the IDs.
* **Filter by project tag:** `tags` (cli: `--tags`; csharp, go: `Tags`) nests each key and its values under `claude_project` (java, php: `claudeProject`; csharp, go: `ClaudeProject`). In JSON, that’s `{"claude_project": {"cost_code": ["CC-4410"]}}`.
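The mapping from these parameters to the URL forms can be sketched in a few lines. This is a minimal sketch for a URL that you write yourself, not the SDK’s own code. The `build_query` helper is hypothetical, and it assumes that tag keys don’t contain brackets.

```python
from urllib.parse import quote


def build_query(group_by=(), claude_project_ids=(), tags=None):
    """Hypothetical helper: turn the three parameters into a query string."""
    pairs = []

    # Keep the brackets in values such as tags.claude_project[cost_code].
    # Assumption: the tag key itself contains no brackets.
    for dimension in group_by:
        pairs.append(f"group_by[]={quote(dimension, safe='[]')}")

    # One entry for each project ID.
    for project_id in claude_project_ids:
        pairs.append(f"claude_project_ids[]={quote(project_id, safe='')}")

    # Flatten {"claude_project": {key: [values]}} into one entry per value,
    # percent-encoding characters such as spaces, "+", "&", and "=".
    for namespace, keys in (tags or {}).items():
        for key, values in keys.items():
            name = f"tags[{namespace}][{quote(key, safe='')}][]"
            for value in values:
                pairs.append(f"{name}={quote(value, safe='')}")

    return "&".join(pairs)


query = build_query(
    group_by=["claude_project_id"],
    tags={"claude_project": {"cost_code": ["CC-4410"]}},
)
print(query)
# group_by[]=claude_project_id&tags[claude_project][cost_code][]=CC-4410
```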

## Project tag filters in request logs

To keep a filter’s value out of the URL and request logs, group by the tag instead of filtering by it, stay within the [limits on grouping](https://platform.claude.com/docs/en/manage-claude/usage-cost-analytics-api/projects-and-project-tags/rules-and-limits#limits-on-grouping), and read only the rows that have that value. Grouping still puts the tag’s key in the URL.
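As a rough sketch, the request groups by the tag and your code picks out the value afterward. The sample rows are abbreviated cost rows with made-up values, and the `rows_for_value` helper is hypothetical.

```python
from decimal import Decimal

# Only the tag's key appears in the query string, never the value.
QUERY = "group_by[]=tags.claude_project[cost_code]"


def rows_for_value(rows, stored_key, value):
    """Hypothetical helper: keep the rows whose tag has the given value."""
    return [
        row
        for row in rows
        if (row["group"]["tags"] or {}).get("claude_project", {}).get(stored_key)
        == value
    ]


# Made-up, abbreviated rows, not a real response.
rows = [
    {
        "group": {"tags": {"claude_project": {"cost_code": "CC-4410"}}},
        "cost": {"amount": "12.000000"},
    },
    {
        "group": {"tags": {"claude_project": {"cost_code": "CC-9001"}}},
        "cost": {"amount": "7.000000"},
    },
]

selected = rows_for_value(rows, "cost_code", "CC-4410")
print(sum(Decimal(row["cost"]["amount"]) for row in selected))  # 12.000000
```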

## Project tag keys and values

These rules apply to the keys and values in requests and in rows:

* **Case:** In a report request, values are case-sensitive, and keys aren’t.
* **Keys in rows:** Rows show a key as it’s stored, which can differ from the spelling that you sent. To read a value from a row in your code, use the key as it’s stored. If you have an Enterprise Admin API key with the `read:project_tags` scope, you can [list your tag keys](https://platform.claude.com/docs/en/manage-claude/project-tags#list-your-tag-keys) as they’re stored.
* **Filters with several values or keys:** Values for the same key combine with OR, and different keys combine with AND.
* **Values in a filter:** A request can filter by up to 20 tag values in total. A request with more returns a `400` error.
* **Special characters:** URL-encode a value that has spaces or other special characters, such as `+` or `&`. URL-encode a `+` or `=` in a key. Do this only in a URL that you write yourself. The SDK and the `ant` CLI encode values and keys for you.
* **Usage with no value for a tag:** To filter for it, add an empty entry: `tags[claude_project][cost_code][]=`. With the SDK or the `ant` CLI, pass an empty string as the value.
* **Keys that your organization hasn’t created:** In a filter on such a key, a value matches nothing, and an empty entry matches all usage.
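One way to see how these filter rules combine is to model them locally. This sketch approximates the rules above and isn’t how the API evaluates a filter. The `matches` helper is hypothetical, and it compares keys after lowercasing them.

```python
def matches(usage_tags, tag_filter):
    """Hypothetical model: does usage with these tags pass the filter?"""
    # Keys aren't case-sensitive, so this model lowercases them.
    stored = {key.lower(): value for key, value in usage_tags.items()}

    # all() is the AND across keys, and `in` is the case-sensitive OR across
    # values. A missing tag reads as "", so only an empty entry matches it.
    return all(
        stored.get(key.lower(), "") in values
        for key, values in tag_filter.items()
    )


tags = {"cost_code": "CC-4410"}
print(matches(tags, {"COST_CODE": ["CC-4410", "CC-9001"]}))  # True
print(matches(tags, {"cost_code": ["cc-4410"]}))  # False
print(matches({}, {"cost_code": [""]}))  # True
```

In this model, a key that your organization hasn’t created needs no special case. No usage has a value for it, so a value matches nothing and an empty entry matches everything.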

## Limits on grouping by project or project tag

These limits apply to a request that groups by project, by project tag, or by both. They don’t apply to a request that only filters by project or project tag. For a report that includes chat and session tags, see [Limits on grouping by `tags.claude_apps`](https://platform.claude.com/docs/en/manage-claude/usage-cost-analytics-api/projects-and-project-tags/rules-and-limits#limits-on-grouping-by-claude-apps).

The limits depend on whether the request also groups by another dimension, such as `model`. Every dimension counts as another dimension except `claude_project_id`, project tags, `cost_type`, and `token_type`.

| [Other dimensions in `group_by[]`](https://platform.claude.com/docs/en/manage-claude/usage-cost-analytics-api#how-results-are-shaped) | `time_bucket_width` | Longest range | Project tags in `group_by[]` |
| ----- | ----- | ----- | ----- |
| None | `1d` or not set | 31 days | Up to 5 |
| None | `1h` | 3 days | Up to 1 |
| None | `1m` | 6 hours | Up to 1 |
| One or more, such as `model` | `1d` or not set | 3 days | Up to 5 |
| One or more | `1h` or `1m` | Not supported | Not supported |

These rules also apply:

* **The API’s limit of five dimensions in `group_by` (curl: `group_by[]`; java, php: `groupBy`; csharp, go: `GroupBy`):** `claude_project_id` counts toward it, and project tags don’t.
* **End of the range:** `ending_at` (java, php: `endingAt`; csharp, go: `EndingAt`) is required if the request sets `time_bucket_width` (java, php: `timeBucketWidth`; csharp, go: `TimeBucketWidth`) or groups by another dimension.
* **`rbac_group_id`:** The same request can’t group by `rbac_group_id` or filter with `rbac_group_ids` (curl: `rbac_group_ids[]`; java: `rbacGroupIds`; php: `rbacGroupIDs`; csharp: `RbacGroupIds`; go: `RBACGroupIDs`).

A request that breaks a limit returns a `400` error.
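To catch these errors before you send a request, you could check the limits in your own code. This is a minimal sketch of the table and rules in this section, without chat and session tags. The `check_grouping` helper is hypothetical. It assumes that a range equal to the longest range is allowed. `cost_type` and `token_type` don’t count toward the five dimensions.

```python
from datetime import timedelta

TAG_PREFIX = "tags.claude_project["
NOT_OTHER = {"claude_project_id", "cost_type", "token_type"}
NOT_COUNTED = {"cost_type", "token_type"}

# (has another dimension, bucket width) -> (longest range, most project tags)
LIMITS = {
    (False, "1d"): (timedelta(days=31), 5),
    (False, "1h"): (timedelta(days=3), 1),
    (False, "1m"): (timedelta(hours=6), 1),
    (True, "1d"): (timedelta(days=3), 5),
}


def check_grouping(group_by, range_length, time_bucket_width=None,
                   has_ending_at=True, rbac_group_ids=()):
    """Hypothetical helper: list the limits that a request appears to break."""
    tags = [d for d in group_by if d.startswith(TAG_PREFIX)]
    dimensions = [d for d in group_by if not d.startswith(TAG_PREFIX)]
    problems = []

    # Project tags, cost_type, and token_type don't count toward the five.
    if len([d for d in dimensions if d not in NOT_COUNTED]) > 5:
        problems.append("more than five dimensions")

    # The remaining limits apply only when grouping by project or project tag.
    if not tags and "claude_project_id" not in dimensions:
        return problems

    has_other = any(d not in NOT_OTHER for d in dimensions)
    if "rbac_group_id" in dimensions or rbac_group_ids:
        problems.append("rbac_group_id can't be combined with this grouping")
    if (time_bucket_width or has_other) and not has_ending_at:
        problems.append("ending_at is required")

    # An unset width uses the same table rows as 1d.
    limit = LIMITS.get((has_other, time_bucket_width or "1d"))
    if limit is None:
        problems.append("unsupported time_bucket_width")
        return problems

    longest_range, max_tags = limit
    # Assumption: a range equal to the longest range is allowed.
    if range_length > longest_range:
        problems.append("range is too long")
    if len(tags) > max_tags:
        problems.append("too many project tags")
    return problems


print(check_grouping(["claude_project_id"], timedelta(days=31)))  # []
print(check_grouping(["claude_project_id", "model"], timedelta(days=31)))
# ['range is too long']
```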

## Parent organization keys

A [parent organization’s key](https://platform.claude.com/docs/en/manage-claude/usage-cost-analytics-api#report-across-a-parent-organization) reports across its child organizations. With that key, these rules apply:

* **Project tags:** A request that groups or filters by project tag returns a `400` error because each organization has its own tags. Use each child organization’s Analytics API key instead.
* **Projects:** Grouping by `claude_project_id` and filtering by `claude_project_ids` (curl: `claude_project_ids[]`; java: `claudeProjectIds`; php: `claudeProjectIDs`; csharp: `ClaudeProjectIds`; go: `ClaudeProjectIDs`) work if every organization that the request reads has access to project tags. Otherwise, the request returns a `400` error. To leave out an organization without access, list the others in `organization_ids` (curl: `organization_ids[]`; java: `organizationIds`; php: `organizationIDs`; csharp: `OrganizationIds`; go: `OrganizationIDs`).
* **Limits:** Grouping by `claude_project_id` is also limited to the first row of the [limits table](https://platform.claude.com/docs/en/manage-claude/usage-cost-analytics-api/projects-and-project-tags/rules-and-limits#limits-on-grouping): no other dimensions, a bucket width of `1d` or not set, and a range of up to 31 days.
* **Project names:** You can’t call [Get Chat Project Usage](https://platform.claude.com/docs/en/api/beta/organization/analytics/apps/chat/projects/list) or [Get Project Usage](https://platform.claude.com/docs/en/api/beta/organization/analytics/projects/list) with a parent organization’s key, so get project names with each child organization’s Analytics API key.
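The **Projects** rule can be sketched as a query that lists only the organizations with access. The `parent_project_query` helper and the organization IDs are hypothetical, and the sketch assumes that you already know which child organizations have access to project tags.

```python
from urllib.parse import quote


def parent_project_query(has_project_tags):
    """Hypothetical helper: group by project across organizations with access."""
    allowed = [org for org, has_access in has_project_tags.items() if has_access]
    if not allowed:
        raise ValueError("no organization has access to project tags")

    pairs = ["group_by[]=claude_project_id"]
    # Listing the organizations with access leaves out the ones without it.
    pairs += [f"organization_ids[]={quote(org, safe='')}" for org in allowed]
    return "&".join(pairs)


# Assumption: placeholder IDs, with access flags that you maintain yourself.
access = {"org-a": True, "org-b": False}
print(parent_project_query(access))
# group_by[]=claude_project_id&organization_ids[]=org-a
```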

## How usage is assigned to projects

Usage that’s assigned to a project when it occurs stays in that project. Some usage can have no project assigned when it occurs:

* Usage in some sessions, such as a Cowork session started on claude.ai or a chat in [Chat and Cowork unified](https://platform.claude.com/docs/en/manage-claude/analytics-api#how-metrics-are-defined). Chat and Cowork unified brings Cowork’s features into claude.ai chat.
* Usage from before a session was added to a project.

This unassigned usage stays in the rows with no project, unless it’s from before December 15, 2026 (UTC). Unassigned usage from before that date works this way:

* **Where it’s listed:** It can be listed under the project that its session had when the data was last calculated. This occurs only if that project’s ID starts with `claude_proj_`. Otherwise, it’s in the rows with no project.
* **How it can move:** A past month’s split by project can be recalculated. The usage can then move into a project for the first time, into another project, or into the rows with no project.
* **Its tag value:** After a move, its tag value becomes the one that its new project had when the usage occurred.
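These cases can be summarized as the set of places where one calculation might list a piece of usage. This is a sketch of the rules as written, not the logic that the API runs. The `possible_listings` helper and the project IDs are hypothetical, and `None` stands for the rows with no project.

```python
from datetime import datetime, timezone

CUTOFF = datetime(2026, 12, 15, tzinfo=timezone.utc)


def possible_listings(occurred_at, assigned_project, session_project):
    """Hypothetical model. None stands for the rows with no project.

    session_project is the session's project when the data was last calculated.
    """
    # Usage that's assigned when it occurs stays in that project.
    if assigned_project is not None:
        return {assigned_project}

    # Earlier unassigned usage can be listed under a claude_proj_ project.
    if (occurred_at < CUTOFF and session_project is not None
            and session_project.startswith("claude_proj_")):
        return {session_project, None}

    return {None}


november = datetime(2026, 11, 1, tzinfo=timezone.utc)
# Assumption: "chan_example" is a placeholder ID.
print(possible_listings(november, None, "chan_example"))  # {None}
```

If you store totals by project for dates before December 15, 2026, they might no longer match a report that you request later.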

## Upgraded projects in reports

Upgrading a classic project, which bundles chats, creates a project with its own `chan_` ID. The classic project keeps its `claude_proj_` ID, so reports can list the project under both IDs. The project tags guide’s rules for [upgraded projects](https://platform.claude.com/docs/en/manage-claude/project-tags/project-ids#upgraded-projects) say when an upgrade copies tags and how to get the upgraded project’s ID.

In a report by project tag, an upgrade has these effects:

* **If the upgrade copied the classic project’s tags:** Usage under both IDs has the same tag value until a tag changes on one of them.
* **If it didn’t:** Usage under the `chan_` ID has no value for a tag if it occurred before that tag was set on that ID.
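To see one total for an upgraded project in a report grouped by `claude_project_id`, you could add up the rows for both IDs. This minimal sketch assumes that you keep your own map from each classic ID to its `chan_` ID. The `totals_by_project` helper and the sample IDs and rows are hypothetical.

```python
from collections import defaultdict
from decimal import Decimal


def totals_by_project(rows, upgraded_ids):
    """Hypothetical helper: sum rows, folding each classic ID into its chan_ ID."""
    totals = defaultdict(Decimal)
    for row in rows:
        project_id = row["group"]["claude_project_id"]
        # IDs that aren't in the map are kept as they are.
        totals[upgraded_ids.get(project_id, project_id)] += Decimal(row["cost"]["amount"])
    return dict(totals)


# Placeholder IDs and made-up, abbreviated rows, not a real response.
upgraded_ids = {"claude_proj_example": "chan_example"}
rows = [
    {"group": {"claude_project_id": "claude_proj_example"}, "cost": {"amount": "5.000000"}},
    {"group": {"claude_project_id": "chan_example"}, "cost": {"amount": "8.000000"}},
]

print(totals_by_project(rows, upgraded_ids))  # {'chan_example': Decimal('13.000000')}
```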

## Chat and session tags

To [include chat and session tags](https://platform.claude.com/docs/en/manage-claude/usage-cost-analytics-api/projects-and-project-tags/chat-and-session-tags), put `claude_apps` in place of `claude_project` when you [group or filter by a tag](https://platform.claude.com/docs/en/manage-claude/usage-cost-analytics-api/projects-and-project-tags/rules-and-limits#group-and-filter-parameters). For example, a filter in a URL is `tags[claude_apps][cost_code][]=CC-4410`. With the SDK or the `ant` CLI, the `tags` (cli: `--tags`; csharp, go: `Tags`) filter nests each key and its values under `claude_apps` (java, php: `claudeApps`; csharp, go: `ClaudeApps`).

The rules for [request logs](https://platform.claude.com/docs/en/manage-claude/usage-cost-analytics-api/projects-and-project-tags/rules-and-limits#project-tag-filters-in-request-logs), [keys and values](https://platform.claude.com/docs/en/manage-claude/usage-cost-analytics-api/projects-and-project-tags/rules-and-limits#project-tag-keys-and-values), and [parent organization keys](https://platform.claude.com/docs/en/manage-claude/usage-cost-analytics-api/projects-and-project-tags/rules-and-limits#if-you-use-a-parent-organizations-key) apply to these tags too.
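Because only `claude_project` or `claude_apps` changes between the two kinds of tag, one small function can produce every form. This is a sketch with a hypothetical `tag_forms` helper, and the names of its result fields are assumptions.

```python
from urllib.parse import quote


def tag_forms(namespace, key, value):
    """Hypothetical helper: the group-by, filter, and nested forms of a tag."""
    if namespace not in ("claude_project", "claude_apps"):
        raise ValueError(f"unexpected tag namespace: {namespace}")

    encoded_key = quote(key, safe="")
    return {
        # Encoded forms for a URL that you write yourself.
        "url_group_by": f"group_by[]=tags.{namespace}[{encoded_key}]",
        "url_filter": f"tags[{namespace}][{encoded_key}][]={quote(value, safe='')}",
        # Unencoded form, because the SDK and the ant CLI encode it for you.
        "nested_filter": {namespace: {key: [value]}},
    }


forms = tag_forms("claude_apps", "cost_code", "CC-4410")
print(forms["url_filter"])  # tags[claude_apps][cost_code][]=CC-4410
```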

Members can add a tag to chats and sessions if its `allow_on_chats_and_sessions` (java, php: `allowOnChatsAndSessions`; csharp, go: `AllowOnChatsAndSessions`) is `true` in [List Project Tag Keys](https://platform.claude.com/docs/en/api/beta/organization/apps/project_tag_keys/list). That request takes an Enterprise Admin API key with the `read:project_tags` scope.

### Limits on grouping by `tags.claude_apps`

Grouping by `tags.claude_apps[<key>]` follows the [limits on grouping by project tag](https://platform.claude.com/docs/en/manage-claude/usage-cost-analytics-api/projects-and-project-tags/rules-and-limits#limits-on-grouping), with these differences:

* **With `claude_project_id`:** `time_bucket_width` (java, php: `timeBucketWidth`; csharp, go: `TimeBucketWidth`) must be `1d` or not set.
* **With any other tag, project tags included:** The limits for grouping with another dimension apply, so the longest range is 3 days. Both kinds of tag count toward the limit of five tags, and neither counts toward the limit of five dimensions.
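These differences can be sketched as a lookup of the longest range for a grouping. The `longest_range` helper is hypothetical. It assumes that `group_by` has at least one `tags.claude_apps` entry, and it returns `None` for a combination that the limits don’t appear to support.

```python
from datetime import timedelta

TAG_PREFIXES = ("tags.claude_apps[", "tags.claude_project[")
NOT_OTHER = {"claude_project_id", "cost_type", "token_type"}
NOT_COUNTED = {"cost_type", "token_type"}
SINGLE_TAG_RANGES = {
    "1d": timedelta(days=31),
    "1h": timedelta(days=3),
    "1m": timedelta(hours=6),
}


def longest_range(group_by, time_bucket_width=None):
    """Hypothetical helper. Assumption: group_by has a tags.claude_apps entry."""
    width = time_bucket_width or "1d"
    tags = [d for d in group_by if d.startswith(TAG_PREFIXES)]
    dimensions = [d for d in group_by if not d.startswith(TAG_PREFIXES)]
    counted = [d for d in dimensions if d not in NOT_COUNTED]

    # Both kinds of tag share the limit of five and aren't counted as dimensions.
    if len(tags) > 5 or len(counted) > 5 or "rbac_group_id" in dimensions:
        return None
    if "claude_project_id" in dimensions and width != "1d":
        return None

    # A second tag of either kind is treated like another dimension.
    if len(tags) > 1 or any(d not in NOT_OTHER for d in dimensions):
        return timedelta(days=3) if width == "1d" else None
    return SINGLE_TAG_RANGES.get(width)


one_tag = ["tags.claude_apps[cost_code]"]
print(longest_range(one_tag).days)  # 31
print(longest_range(one_tag + ["tags.claude_project[cost_code]"]).days)  # 3
```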