---
title: Troubleshoot reports by project and project tag
url: https://platform.claude.com/docs/en/manage-claude/usage-cost-analytics-api/projects-and-project-tags/troubleshooting
description: Fix errors from requests that group or filter by project or project tag, and find out why rows are null, changed, or don't add up.
featureMetadata:
  status: beta
  betaHeader: analytics-usage-cost-2026-08-24
---

This page lists the `400` errors that the Usage and Cost Analytics API returns for a [report by project and project tag](https://platform.claude.com/docs/en/manage-claude/usage-cost-analytics-api/projects-and-project-tags), and it explains rows that can look wrong.

## Start with the latest version

If you use the SDK or the `ant` CLI, make sure that you have the latest version. See [Client SDKs](https://platform.claude.com/docs/en/cli-sdks-libraries/overview#client-sdks) or [CLI installation](https://platform.claude.com/docs/en/cli-sdks-libraries/cli/quickstart#installation).

## A request returns a `400` error

Find the cause that fits your request:

| Cause | Fix |
| ----- | ----- |
| Your organization doesn’t have access to project tags. | Check who has access in [Track spend by cost code with project tags](https://support.claude.com/en/articles/18251257-track-spend-by-cost-code-with-project-tags). |
| The request groups by a tag key that your organization hasn’t created. | Check the tag key against the tag’s name on the [tags page](https://claude.ai/admin-settings/tags) in claude.ai. |
| The request breaks a limit on grouping. The message states the limit. | Change the request to fit the [limits on grouping by project or project tag](https://platform.claude.com/docs/en/manage-claude/usage-cost-analytics-api/projects-and-project-tags/rules-and-limits#limits-on-grouping). |
| The request filters by more than 20 tag values in total. | Send fewer values in each request. |
| The request groups or filters by project tag with a parent organization’s key. | Use each child organization’s Analytics API key instead. |
| The request groups or filters by project with a parent organization’s key, and an organization that it reads doesn’t have access to project tags. | List only the organizations that have access in `organization_ids` (curl: `organization_ids[]`; java: `organizationIds`; php: `organizationIDs`; csharp: `OrganizationIds`; go: `OrganizationIDs`). The other [rules for parent organizations](https://platform.claude.com/docs/en/manage-claude/usage-cost-analytics-api/projects-and-project-tags/rules-and-limits#if-you-use-a-parent-organizations-key) still apply. |

## Every row has no project or no tag value

Check these causes:

* **The request doesn’t group by that dimension:** `claude_project_id` (java: `claudeProjectId`; php: `claudeProjectID`; csharp, go: `ClaudeProjectID`) is `null` (python: `None`; ruby: `nil`; java: `Optional.empty()`; go: `""`) on every row unless you group by it. `tags` (csharp, go: `Tags`) is `null` (python: `None`; ruby, go: `nil`; java: `Optional.empty()`) on every row unless you group by a tag.
* **Your code reads the value with a different spelling of the key:** Use the [tag key as it’s stored](https://platform.claude.com/docs/en/manage-claude/usage-cost-analytics-api/projects-and-project-tags/rules-and-limits#project-tag-keys-and-values), which is the spelling that rows show.

If neither cause fits, see [Some rows have no project or no tag value](https://platform.claude.com/docs/en/manage-claude/usage-cost-analytics-api/projects-and-project-tags/troubleshooting#rows-with-no-project-or-tag-value).
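
You can test for both causes in code. This sketch reads each row as a dictionary. The row’s `group` holds `claude_project_id` and `tags`, and `tags` nests each project tag key under `claude_project`. The `diagnose_empty_rows` helper and the sample row are hypothetical.

```python
def diagnose_empty_rows(rows, tag_key):
    """Hypothetical helper: list likely reasons that every row looks empty."""
    if not rows:
        return []
    reasons = []
    if all(row["group"]["claude_project_id"] is None for row in rows):
        reasons.append("possibly not grouped by project")
    if all(row["group"]["tags"] is None for row in rows):
        reasons.append("possibly not grouped by a tag")
    else:
        # Project tag keys are nested under claude_project.
        stored_keys = {
            key
            for row in rows
            for key in (row["group"]["tags"] or {}).get("claude_project", {})
        }
        if tag_key not in stored_keys:
            reasons.append(f"rows spell the key as one of {sorted(stored_keys)}")
    return reasons


# Hypothetical row from a request that groups by a tag but not by project.
sample_rows = [
    {
        "group": {
            "claude_project_id": None,
            "tags": {"claude_project": {"cost_code": "alpha"}},
        }
    }
]
for reason in diagnose_empty_rows(sample_rows, "Cost_Code"):
    print(reason)
```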

## Some rows have no project or no tag value

If your report includes chat and session tags, see [A `tags.claude_apps` value is `null`](https://platform.claude.com/docs/en/manage-claude/usage-cost-analytics-api/projects-and-project-tags/troubleshooting#claude-apps-value-is-null) instead.

These rows are expected. There are two kinds, and a report that’s grouped by both project and project tag lists them as separate rows.

In that report, a row with no project ID has no tag value either. It holds this usage and cost:

* **Outside a project:** Usage outside a project, even if [its chat or session has a tag](https://support.claude.com/en/articles/18251257-track-spend-by-cost-code-with-project-tags#h_bad620a140).
* **Other products:** Usage from [products that don’t record a project](https://support.claude.com/en/articles/18251257-track-spend-by-cost-code-with-project-tags).
* **Before reporting by project:** Most usage from before reporting by project was available to your organization.
* **No project assigned at the time:** Some [usage that had no project assigned when it occurred](https://platform.claude.com/docs/en/manage-claude/usage-cost-analytics-api/projects-and-project-tags/rules-and-limits#which-usage-can-change-projects), even though its session has a project.
* **Projects that a person can’t open:** Some usage from Claude Code or Cowork on a person’s own computer, if it’s for a project that they can’t open. The project might be deleted, outside your organization, or another person’s private project.
* **Research:** Part of each claude.ai Research run’s cost. The chat’s own messages still count under its project.

A row with a project ID and no tag value holds usage in a project that had no value for the tag when the usage occurred. One example is an [upgraded project whose tags weren’t copied](https://platform.claude.com/docs/en/manage-claude/usage-cost-analytics-api/projects-and-project-tags/rules-and-limits#if-a-project-was-upgraded).

To list only the rows that have no tag value, [filter for usage with no value](https://platform.claude.com/docs/en/manage-claude/usage-cost-analytics-api/projects-and-project-tags/rules-and-limits#project-tag-keys-and-values).
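
To see how much cost falls into each kind of row, you can total them separately. This sketch assumes a report that’s grouped by both project and project tag. It reads the project ID and tag value from each row’s `group` and the cost from `cost.amount`. The `total_by_kind` helper and the sample rows are hypothetical.

```python
from collections import defaultdict
from decimal import Decimal


def total_by_kind(rows, tag_key):
    """Hypothetical helper: total cost for each kind of row."""
    totals = defaultdict(Decimal)
    for row in rows:
        tags = row["group"]["tags"] or {}
        if row["group"]["claude_project_id"] is None:
            kind = "no_project"  # These rows have no tag value either.
        elif tags.get("claude_project", {}).get(tag_key) is None:
            kind = "project_without_value"
        else:
            kind = "tagged"
        totals[kind] += Decimal(row["cost"]["amount"])  # amount is a decimal string.
    return dict(totals)


# Hypothetical rows.
rows = [
    {
        "group": {
            "claude_project_id": None,
            "tags": {"claude_project": {"cost_code": None}},
        },
        "cost": {"amount": "4.00"},
    },
    {
        "group": {
            "claude_project_id": "chan_example",
            "tags": {"claude_project": {"cost_code": None}},
        },
        "cost": {"amount": "1.50"},
    },
    {
        "group": {
            "claude_project_id": "chan_example",
            "tags": {"claude_project": {"cost_code": "alpha"}},
        },
        "cost": {"amount": "2.25"},
    },
]
print(total_by_kind(rows, "cost_code"))
```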

## A tagged project shows the previous value or no value

If you changed the project tag recently, check the report again later. For other causes, see what the project tags guide says about [a report that shows the previous value or no value](https://platform.claude.com/docs/en/manage-claude/project-tags/troubleshooting#report-shows-previous-value).

## The rows don’t add up to the total

The total comes from [the same request with its group-by values left out](https://platform.claude.com/docs/en/manage-claude/usage-cost-analytics-api/projects-and-project-tags#check-the-result). A difference in the last few decimal places is rounding. To find the cause of a larger difference, follow these steps in order:

1. Check that you added the rows with no project or no tag value.
2. Compare the `data_refreshed_at` (java, php: `dataRefreshedAt`; csharp, go: `DataRefreshedAt`) timestamps of the report and the total. Each response has one beside `data` (csharp, go: `Data`). If they differ, the data was refreshed between the requests, so send both again.
3. If the timestamps match, check that you read every page.
4. If you read every page, send both requests again, because results can change between pages.

The timestamp can’t reveal a change between pages, because every page of a report repeats the first page’s timestamp.
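
The checks above can be sketched as one function. It uses the `data` and `data_refreshed_at` fields from each response and the `cost.amount` field from each row. The rounding tolerance, the `check_total` helper, and the sample responses are assumptions.

```python
from decimal import Decimal


def sum_cost(rows):
    # Include every row, even rows with no project or no tag value.
    # cost.amount holds a decimal string.
    return sum((Decimal(row["cost"]["amount"]) for row in rows), Decimal(0))


def check_total(report_pages, total_response, tolerance=Decimal("0.001")):
    """Hypothetical helper: suggest the next step for a mismatch."""
    report_rows = [row for page in report_pages for row in page["data"]]
    difference = abs(sum_cost(report_rows) - sum_cost(total_response["data"]))
    if difference <= tolerance:  # Assumption: this tolerance covers rounding.
        return "match"
    # Every page repeats the first page's timestamp, so one comparison is enough.
    if report_pages[0]["data_refreshed_at"] != total_response["data_refreshed_at"]:
        return "data refreshed: send both requests again"
    return "check that you read every page, then send both requests again"


# Hypothetical responses with placeholder timestamps.
pages = [
    {"data_refreshed_at": "t1", "data": [{"cost": {"amount": "3.00"}}]},
    {"data_refreshed_at": "t1", "data": [{"cost": {"amount": "2.00"}}]},
]
total = {"data_refreshed_at": "t1", "data": [{"cost": {"amount": "5.0004"}}]}
print(check_total(pages, total))  # match
```

`Decimal` keeps the sum from adding floating-point error of its own.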

## A past month’s rows changed

Changes are expected, because no fixed date marks a month as final. Start with these two causes. If your organization’s total also changed, the first cause applies:

* **Usage and cost changed:** They can change later under the API’s [data freshness](https://platform.claude.com/docs/en/manage-claude/usage-cost-analytics-api#data-freshness) rules. A month can be incomplete even if its rows add up and `data_refreshed_at` (java, php: `dataRefreshedAt`; csharp, go: `DataRefreshedAt`) is after the month’s end.
* **Usage moved between projects:** Some usage from before December 15, 2026 (UTC) [can change projects](https://platform.claude.com/docs/en/manage-claude/usage-cost-analytics-api/projects-and-project-tags/rules-and-limits#which-usage-can-change-projects). A move leaves your organization’s total unchanged.
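
If you saved an earlier copy of the report, you can compare it with a new one to tell the causes apart. This sketch assumes that each copy is a map from project ID (or `None`) to cost. The `compare_snapshots` helper and the sample values are hypothetical.

```python
from decimal import Decimal


def compare_snapshots(before, after):
    """Hypothetical helper: return whether the total changed, and each project's change."""
    changes = {}
    for project_id in before.keys() | after.keys():
        # A project that's missing from one copy counts as zero there.
        delta = after.get(project_id, Decimal(0)) - before.get(project_id, Decimal(0))
        if delta != 0:
            changes[project_id] = delta
    total_changed = sum(changes.values(), Decimal(0)) != 0
    return total_changed, changes


# Hypothetical copies in which 2.00 moves from no project to a project.
before = {None: Decimal("5.00"), "chan_example": Decimal("1.00")}
after = {None: Decimal("3.00"), "chan_example": Decimal("3.00")}
total_changed, changes = compare_snapshots(before, after)
print(total_changed)  # False
```

An unchanged total is consistent with a move between projects, but it doesn’t prove one.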

## A project tag filter returns no rows or all usage

Check the filter’s value and tag key against the [rules for keys and values](https://platform.claude.com/docs/en/manage-claude/usage-cost-analytics-api/projects-and-project-tags/rules-and-limits#project-tag-keys-and-values):

* **No rows:** Match the value’s case, because values are case-sensitive. A value on a tag key that your organization hasn’t created matches nothing.
* **All usage:** An empty entry on a tag key that your organization hasn’t created matches all usage.
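
You can catch both problems before you send the request. This sketch assumes that you keep your own map of tag keys to values and that an empty entry is an empty string. It ignores case in tag keys, because keys in a report request aren’t case-sensitive. The `check_filter` helper and the sample tags are hypothetical.

```python
def check_filter(key, value, known_tags):
    """Hypothetical helper: warn about a filter that might match nothing or everything."""
    # Keys aren't case-sensitive in a report request.
    known_tags = {name.casefold(): values for name, values in known_tags.items()}
    key = key.casefold()
    if key not in known_tags:
        # Assumption: an empty entry is represented as an empty string.
        if value == "":
            return "unknown key: matches all usage"
        return "unknown key: matches nothing"
    if value == "" or value in known_tags[key]:
        return "ok"
    # Values are case-sensitive, so look for one that differs only in case.
    for known in known_tags[key]:
        if known.casefold() == value.casefold():
            return f"check case: did you mean {known!r}?"
    return "value not in your list"


# Hypothetical tags that your organization has created.
known_tags = {"cost_code": ["Alpha", "Beta"]}
print(check_filter("cost_code", "alpha", known_tags))  # check case: did you mean 'Alpha'?
```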

## A project appears in more than one row

This is expected. Compare the rows’ IDs and tag values:

* **Same ID, same value:** The request sets `time_bucket_width` (java, php: `timeBucketWidth`; csharp, go: `TimeBucketWidth`) or groups by another dimension, so each period or combination gets its own row.
* **Same ID, different values:** The project’s tag value was set, changed, or removed during the range. Each value that has usage or cost gets its own row.
* **Different IDs:** The project [was upgraded](https://platform.claude.com/docs/en/manage-claude/usage-cost-analytics-api/projects-and-project-tags/rules-and-limits#if-a-project-was-upgraded), so reports can list it under a `claude_proj_` ID and a `chan_` ID.
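
If you want one total for each project, you can combine the rows yourself. This sketch assumes that you keep your own map that pairs the two IDs of each upgraded project. The `roll_up` helper, the `aliases` map, and the sample rows are hypothetical.

```python
from collections import defaultdict
from decimal import Decimal


def roll_up(rows, aliases):
    """Hypothetical helper: total cost per project across periods and tag values."""
    totals = defaultdict(Decimal)
    for row in rows:
        project_id = row["group"]["claude_project_id"]
        # Count both IDs of an upgraded project under one ID.
        totals[aliases.get(project_id, project_id)] += Decimal(row["cost"]["amount"])
    return dict(totals)


# Assumption: you maintain this pairing yourself.
aliases = {"claude_proj_example": "chan_example"}
# Hypothetical rows, where cost.amount is a decimal string.
rows = [
    {"group": {"claude_project_id": "claude_proj_example"}, "cost": {"amount": "1.00"}},
    {"group": {"claude_project_id": "chan_example"}, "cost": {"amount": "2.00"}},
    {"group": {"claude_project_id": "chan_example"}, "cost": {"amount": "0.50"}},
]
print(roll_up(rows, aliases))
```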

## A project has no name

Check the project’s ID:

* **IDs that start with `chan_`:** Call [Get Project Usage](https://platform.claude.com/docs/en/api/beta/organization/analytics/projects/list), not Get Chat Project Usage. Its `project_name` (java, php: `projectName`; csharp, go: `ProjectName`) is `null` (python: `None`; ruby: `nil`; java: `Optional.empty()`; go: `""`) for a private project, a deleted project, or a project with no name. You might not be able to match those IDs to names.
* **IDs that start with `claude_proj_`:** [Get Chat Project Usage](https://platform.claude.com/docs/en/api/beta/organization/analytics/apps/chat/projects/list) leaves out projects with no chat activity in the range from `starting_date` (java, php: `startingDate`; csharp, go: `StartingDate`) to `ending_date` (java, php: `endingDate`; csharp, go: `EndingDate`). If a project had chat activity outside the range, a wider range can return its name. The range can start as early as January 1, 2026.
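
The ID prefix tells you which endpoint to call. This sketch sorts IDs by prefix and falls back to the ID when no name is available. It doesn’t call the API, and the helpers, sample IDs, and `names` map are hypothetical.

```python
def group_by_lookup(project_ids):
    """Hypothetical helper: sort IDs by the endpoint that can return their names."""
    groups = {"Get Project Usage": [], "Get Chat Project Usage": []}
    for project_id in project_ids:
        if project_id is None:
            continue  # Rows with no project have no name to look up.
        if project_id.startswith("chan_"):
            groups["Get Project Usage"].append(project_id)
        elif project_id.startswith("claude_proj_"):
            groups["Get Chat Project Usage"].append(project_id)
    return groups


def label(project_id, names):
    """Show the name if there is one, or else the ID."""
    return names.get(project_id) or project_id


# Hypothetical IDs, and names collected from both endpoints.
groups = group_by_lookup(["chan_one", "claude_proj_two", None])
names = {"chan_one": None, "claude_proj_two": "Roadmap"}
print(label("chan_one", names))  # chan_one
print(label("claude_proj_two", names))  # Roadmap
```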

## A `tags.claude_apps` value is `null`

If every row has no value, check that the request groups by `tags.claude_apps[<key>]` and that your code reads the value from `claude_apps` with the [tag key as it’s stored](https://platform.claude.com/docs/en/manage-claude/usage-cost-analytics-api/projects-and-project-tags/rules-and-limits#project-tag-keys-and-values). Also check that the tag is [allowed on chats and sessions](https://platform.claude.com/docs/en/manage-claude/usage-cost-analytics-api/projects-and-project-tags/chat-and-session-tags#before-you-begin).
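
A strict lookup separates a mistake in your code from a value that’s really `null`. `claude_apps` is a map inside the row’s `group.tags`, and a row with no value shows the grouped key’s value as `null`. The `read_app_tag` helper and the sample row are hypothetical.

```python
def read_app_tag(row, key):
    """Hypothetical helper: return the tag value, or None if the row has no value."""
    if row["group"]["tags"] is None:
        raise ValueError("tags is null: check that the request groups by a tag")
    # claude_apps maps each grouped tag key to a value or None.
    values = row["group"]["tags"]["claude_apps"]
    if key not in values:
        raise KeyError(f"{key!r} not found: rows show {sorted(values)}")
    return values[key]


# Hypothetical row for usage that had no value for the tag.
row = {"group": {"tags": {"claude_apps": {"cost_code": None}}}}
print(read_app_tag(row, "cost_code"))  # None
```

A lenient lookup such as `dict.get` would return `None` for a misspelled key too, which hides the mistake.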

Rows with no value are expected, even if the tag is required. They hold this usage and cost:

* Usage in a project that had no value for the tag, even if its chat or session had one before moving there
* Usage in a chat or session that had no value for the tag, which includes every incognito chat
* Usage from [apps where members can’t set tags](https://support.claude.com/en/articles/18251257-track-spend-by-cost-code-with-project-tags)
* Usage that occurred in a project but has no project recorded
* Some usage in a tagged chat or session, because the app didn’t send the tag with it
* Part of each claude.ai Research run’s cost, even if the chat has a tag

## A `tags.claude_apps` value starts with `anthropic:unknown`

This text appears when a member’s Claude app sends a value that matches none of the tag’s values. To find out who to ask for the right value, filter by the text that the row shows and group by `actor` instead of the tag.
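
To collect the text to filter by, you can scan the rows for the prefix. `claude_apps` is a map inside the row’s `group.tags`. The `unknown_values` helper and the sample rows are hypothetical, and the text after the prefix is a placeholder.

```python
UNKNOWN_PREFIX = "anthropic:unknown"


def unknown_values(rows, key):
    """Hypothetical helper: list each distinct value that starts with the prefix."""
    found = set()
    for row in rows:
        # claude_apps maps each grouped tag key to a value or None.
        value = row["group"]["tags"]["claude_apps"][key]
        if value is not None and value.startswith(UNKNOWN_PREFIX):
            found.add(value)
    return sorted(found)


# Hypothetical rows. The "-placeholder" suffix isn't a real format.
rows = [
    {"group": {"tags": {"claude_apps": {"cost_code": "alpha"}}}},
    {"group": {"tags": {"claude_apps": {"cost_code": None}}}},
    {"group": {"tags": {"claude_apps": {"cost_code": UNKNOWN_PREFIX + "-placeholder"}}}},
]
for text in unknown_values(rows, "cost_code"):
    print(f"Filter by {text!r} and group by actor")
```

Pass each value to the filter exactly as the row shows it.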
